AI roles as Delegation outcomes

Lesson 7 · 30 min

In this lesson

By the end, you’ll be able to:
  • Distinguish five common Delegation decision outcomes
  • Make more intentional decisions about whether AI-generated material appears in the final work the audience encounters
  • Map your own AI touchpoints to the roles they occupy

AI Roles as Delegation Outcomes · 7 min

Summary

This video names the five shapes a Delegation decision tends to take. They split along one clear line: whether AI-generated material appears in the final work the audience encounters. No AI, Consultant, and Tool Builder sit on one side of the line. Co-Creator and Medium sit on the other.

Key takeaways

  • Five outcomes: No AI, Consultant, Tool Builder, Co-Creator, Medium.
  • The dividing line: does AI-generated material appear in the final work the audience encounters?
  • The roles are a vocabulary for decisions, and each role has its own Diligence profile.

Exercises

Where Your Practice Actually Sits

Map where AI actually shows up in your practice, then rehearse how a boundary could quietly be crossed.

Lesson reflection

  • Did anything in your touchpoint map surprise you, and had you been deliberately avoiding looking at it?
  • Which role felt most comfortable to claim, and which would you hesitate to say out loud to a client or peer? What is behind the hesitation?

What's next

The final lesson assembles everything you have built (the articulation, the lens analyses, the decision memo, and the role map) into the culminating artifact of the course: your personal AI use policy.