Claude Academy
Quiz 1 of 1 · AI Fluency for creative work
Course quiz
Quiz · 6 min
Introduction
    Welcome to AI Fluency for creative work
The Creative Lenses
    The creative value lens
    The production lens
The AI Fluency Framework
    The 4D Framework
The Inner Loop
    Description and Discernment
The Outer Loop
    Delegation and Diligence
Putting it all together
    AI roles as Delegation outcomes
    Putting it all together
Conclusion and badge
    Course quiz
    Completion badge