In this lesson

By the end, you’ll be able to:
  • Apply Delegation (Problem Awareness, Platform Awareness, and Task Delegation) to a real project
  • Work through the Diligence checks: Creation, Transparency, and Deployment
  • Recognize the common pitfalls of AI use, and know when to delegate and when not to

Delegation and Diligence

Delegation and Diligence · 10 min

Summary

This video points your analytical toolkit at an actual decision, using the Delegation-Diligence loop to work out when and how to apply AI to your creative work. It also names the common pitfalls of using AI in creative practice and helps you build the judgment to know when to step back and not delegate.

Key takeaways

  • Problem Awareness comes first: be clear on the problem you are actually solving before reaching for a tool. Platform Awareness comes next: you cannot decide what to hand to a tool you do not understand. Then Task Delegation assigns the work, and Creation, Transparency, and Deployment Diligence help you delegate responsibly.
  • Check finished work against your standards.
  • Convergence and skill atrophy are the long-term pitfalls; reaching for AI when you do not know what you want is the immediate one.

Exercises

The Decision Memo

Run one real project through the full outer loop of Delegation and Diligence, and produce a one-page decision memo you can stand behind. The starting position is no AI; the analysis determines whether and how you opt in.

Lesson reflection

  • If a peer challenged a Delegation call, could you defend it?
  • Which Diligence check did you find yourself wanting to skip, and what does that tell you?

What's next

Delegation decisions tend to collect around five recognizable roles. The next lesson gives you the vocabulary and asks where your own practice already sits.