In this lesson

By the end, you’ll be able to:
  • Describe your practice across what you make, how you make it, and how you work
  • Convert those descriptions into explicit standards for evaluating work, whether it is yours or an AI's
  • Test your standards against your own past work

Description and Discernment for Your Practice

Description and Discernment for Your Practice · 9 min

Summary

This video applies the inner loop of Description and Discernment to your own creative practice: you articulate what you make, how you make it, and how you work, then turn that articulation into explicit standards for evaluating work.

Key takeaways

  • AI cannot serve a practice you have not described, and you cannot evaluate output against standards you have not made explicit.
  • Your practice has three layers: Product (what you make), Process (how you make it), and Performance (how you work). Each runs its own Description and Discernment loop.
  • Process standards live at the step level: that is what lets you judge whether AI at a given step served the work or undermined it.
  • Performance here means your behavior as a working creator; it is the layer most affected by AI over time.

Exercises

Practice Articulation Workbook

Describe your own practice in terms of what you make, how you make it, and how you work. Then convert those descriptions into standards clear enough that a peer could apply them to work that is not yours. Finally, calibrate: test your standards against one of your older pieces to confirm they can tell adequate work from excellent work.

Lesson reflection

  • Which layer was hardest to articulate, and why? What surprised you in your honest process map?

What's next

You now have a described practice and explicit standards. The next lesson applies that toolkit to an actual decision about one real piece of work: whether AI belongs in it, where it belongs, and what responsibilities follow.