In this lesson

By the end, you’ll be able to:
  • Trace the full analytical flow from articulated practice to documented decisions
  • Assemble a personal AI use policy that reflects your specific practice
  • Stress-test the policy against realistic situations

Putting It All Together

Putting It All Together · 12 min

Summary

This video uses one illustrator's work and workflows to walk through the full analytical flow: articulating your practice, analyzing your work with the lenses, and applying Delegation and Diligence to reach different outcomes for different pieces of work.

Key takeaways

  • There is no single position on AI use; you decide it mode by mode and task by task.
  • Three questions anchor the policy: where AI fits and where it does not, what you disclose and to whom, and when you will revisit the policy.
  • A policy without revision triggers goes stale silently.

Exercises

Your Personal AI Use Policy

Assemble everything you have built into one living policy. Decide the role AI plays across your modes of work, set your disclosure commitments by audience, name the triggers that will make you revisit it, then stress-test it against three real situations and sign it.

Lesson reflection

  • Which single decision in your policy would have been different, or absent, without the analysis behind it?
  • Compared with your Starting Position Snapshot, what has changed in your stance, and what has stayed the same? Did the policy answer the concern you named, manage it, or draw a line around it?

What's next

Next you will take a short assessment to earn your certificate.