In this lesson

By the end, you’ll be able to:
  • Describe the four AI Fluency competencies
  • Recognize the Two Nested Loops and how each loop works in practice
  • Understand how this course uses the loops differently: the inner loop to articulate your own practice, the outer loop to make decisions about AI's role in it

Already taken AI Fluency: Framework and Foundations? The video will be familiar, and you are welcome to skim it. The exercise is new and specific to creative practice. We recommend doing it even if you skip the video, because the next lessons build directly on it.

The 4D Framework

The 4D Framework · 12 min

Summary

This video introduces the AI Fluency Framework. AI Fluency is the ability to interact with AI systems in ways that are effective, efficient, ethical, and safe. The framework breaks fluency into four interconnected competencies: Delegation, Description, Discernment, and Diligence. The video examines each competency and demonstrates how the four form the Two Nested Loops.

Key takeaways

  • AI Fluency means interacting with AI systems in ways that are effective, efficient, ethical, and safe.
  • The 4D Framework consists of four interlocking competencies: Delegation, Description, Discernment, and Diligence.
  • The competencies form Two Nested Loops: Description and Discernment run inside the work (the inner loop); Delegation and Diligence run around it (the outer loop).

Exercises

Part I: The Loops in Motion

Watch the Two Nested Loops play out in a real creative project. Step through six moments with Maya as she develops a mini-comic, name the competency each moment shows, and then see how the inner and outer loops nest. Finish by finding the same loops in a collaboration of your own.

Part II: Now find your own loops

Now it is your turn. Think of a collaboration of your own: with an AI system, with a human (an editor, printer, contractor, or co-writer), or one of each.

  1. Where do you run the inner loop: describing what you want, evaluating what comes back, refining? Where does that loop break down?
  2. Where does the outer loop operate: the decisions about what gets handed over and what stays yours, and the responsibilities you carry when the work goes into the world?
  3. How do the two loops interact in your practice?
  4. If you compared a human collaboration with an AI one, what did the human collaborator do that you had to do yourself when working with the AI?

Lesson reflection

  • In your own collaboration, which loop runs more deliberately, and which mostly runs on instinct?

What's next

In the next lesson, we put the inner loop to work on your own practice. You will describe what you make, how you make it, and how you work, then convert those descriptions into standards you can evaluate against.