In this lesson

By the end, you’ll be able to:
  • Analyze any creative work through the Creative Value Lens and understand how its dimensions interact
  • Better answer the authenticity question: "if AI touched it, is it still mine?"
  • Surface mismatches between what you value and what your audience or market values

The Creative Value Lens

The Creative Value Lens · 10 min

Summary

This video introduces the first analytical tool, the Creative Value Lens, which names three kinds of value that creative work produces: Creative Expression, Human Connection, and Distinctiveness. It examines each dimension, how the three interact, and how authenticity relates to the value of creative work.

Key takeaways

  • Expression is the experience the work produces.
  • Connection is the relationship it facilitates.
  • Distinctiveness is what makes it unlike any other work.
  • Authenticity has two parts (the decisions in the work itself and what the audience perceives), and it ties most directly to Connection.
  • The dimensions push and pull on each other, and introducing AI changes them.
  • Mismatches between your priorities and your audience's priorities are worth naming.

Exercises

Your Work Through the Lens

Run the Creative Value Lens on three real pieces of your own work. For each, rate Expression, Connection, and Distinctiveness and say why in terms specific to that piece, not the category it belongs to. Then hunt for one mismatch between what you value and what your audience or market values, and rehearse one trade-off where pushing one dimension harder would cost another.

Lesson reflection

  • Which rating was hardest to justify, and was the difficulty in the work or in your honesty about it?
  • Which dimension would hurt most if it changed without your noticing?

What's next

The Value Lens describes what your work is for. The next lesson introduces its partner, the Production Lens, which describes what that work costs to make.