In this lesson

By the end, you’ll be able to:
  • Break your work's costs into three production constraints: Time, Effort, and Resources
  • Explain Technological Complexity and how technology rearranges constraints rather than simply removing them
  • Audit a specific AI tool against a specific project: what it lowers, raises, shifts, and introduces

The Production Lens

The Production Lens · 12 min

Summary

This video introduces the Production Lens, which has two parts: Production Constraints (the baseline costs of making creative work) and Technological Complexity (how technology acts on those constraints). It closes on a structural observation: as production constraints fall, the Value Lens dimensions matter more, not less. When baseline output is cheap, what sets a piece of work apart is what it is for and what makes it specific.

Key takeaways

  • The Production Lens has two components: Production Constraints (Time, Effort, Resources) and Technological Complexity (how technology acts on those constraints).
  • Technology rarely just reduces constraints; it rearranges them.
  • AI shifts effort from execution to direction. Direction depends on knowing what you want and recognizing quality.
  • As constraints fall, the Value Lens matters more and becomes the differentiator.

Exercises

Production Lens Audit

Audit one real project through the Production Lens. Break it into its actual stages and name the Time, Effort, and Resources each one costs. Then take one AI tool and map, stage by stage, which costs it lowers, raises, shifts, and introduces. Finally, decide honestly whether the new and shifted costs are smaller or larger than the savings.

Lesson reflection

  • Of the new constraints AI introduces, which one most applies to you and your creative work?

What's next

You now have both lenses, Value and Production, for analyzing your creative practice. The next lesson introduces the 4D Framework.