Welcome to AI Fluency for Creative Work

Lesson 1 · 15 min

In this lesson

By the end, you'll be able to:

  • Understand who this course is for and what it will and won't do
  • Recognize the course's central stance: begin without AI, and let analysis determine whether and how to opt in
  • Name the concerns this course is designed to help you navigate

Welcome to AI Fluency for Creative Work · 5 min

Summary

This video frames the moment creators are in and sets out the central stance of the course: begin without AI, then apply the course's analytical tools to make informed, intentional decisions about using AI in your creative practice.

Key takeaways

  • The starting place is no AI; from there, the tools in this course help you determine whether and how to use AI in your practice.
  • "No AI" and "AI integration" are both legitimate outcomes. What matters is that the outcome is the result of analysis, not a default.
  • The work of the course is upstream of prompting: by the time you write a prompt, the important decisions have already been made.

The course builds in stages, each adding a tool you will use on your own work.

Exercises

Starting Position Snapshot

Before you work through the course, capture where you stand today. In a few honest notes, describe your current relationship to AI in your creative work, name which of the five concerns resonates most and the experience or fear behind it, and write one sentence on what you want to be able to do by the end. You will return to this snapshot in the final lesson to see what changed.

Your gut stance. In one paragraph, describe your current relationship to AI in your creative work: curious, hostile, already using it, avoiding it, conflicted, whatever is true. Don't polish it.

Part I: Which concern is yours? The video named the five concerns listed here. Which resonates most, and what specific experience or fear sits behind it?

  • Authenticity anxiety
  • Dependence
  • Settling for good enough
  • Slop fatigue and guilt by association
  • "What I do is worthless"

Part II: What you want. Write one sentence: "By the end of this course, I want to be able to..."

Lesson reflection

  • Where did your current stance on AI come from: analysis, experience, or the surrounding discourse?

What's next

In the next lesson, we pick up the first analytical tool: the Creative Value Lens, which gives you vocabulary for what your work is for.